---
title: Claude Opus 4.8
url: https://platform.claude.com/docs/en/models/opus-4-8/overview
description: "Claude Opus 4.8 reference: lifecycle status, model IDs on every platform, context window, output limits, pricing, and migration resources. Claude Opus 4.8 is a legacy model; Claude Opus 5.6 is the current Opus model."
---

**Legacy.** Released May 28, 2026.

Claude Opus 4.8 is still available, but consider migrating to Claude Opus 5.6, the current Opus model. [See Claude Opus 5.6](https://platform.claude.com/docs/en/models/opus-5-6/overview) · [Migrate to Claude Opus 5.6](https://platform.claude.com/docs/en/models/opus-5-6/migration-guide#migrating-from-claude-opus-4-8)

Model ID: `claude-opus-4-8`

Context window: 1M tokens · Max output: 128K tokens · Input pricing: $5 / MTok · Output pricing: $25 / MTok
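
The following minimal sketch shows where the model ID and the output limit fit in a synchronous Messages API request. The endpoint URL, the header names, the `2026-10-21` version string, and the `ANTHROPIC_API_KEY` variable are not stated on this page; they follow the API reference. `build_request` is a hypothetical helper, and 128K is read as 128,000 tokens.

```python
import json
import os
import urllib.request

MODEL_ID = "claude-opus-4-8"
MAX_OUTPUT_TOKENS = 128_000  # "128K" read as 128,000.


def build_request(prompt: str, api_key: str, max_tokens: int = 1024) -> urllib.request.Request:
    """Hypothetical helper: build, but do not send, a Messages API request."""
    if not 1 <= max_tokens <= MAX_OUTPUT_TOKENS:
        raise ValueError(f"max_tokens must be between 1 and {MAX_OUTPUT_TOKENS}")
    body = {
        "model": MODEL_ID,
        "max_tokens": max_tokens,
        "messages": [{"role": "user", "content": prompt}],
    }
    # Endpoint, header names, and version string follow the API reference.
    return urllib.request.Request(
        "https://api.anthropic.com/v1/messages",
        data=json.dumps(body).encode("utf-8"),
        headers={
            "x-api-key": api_key,
            "anthropic-version": "2026-10-21",
            "content-type": "application/json",
        },
        method="POST",
    )


# Send the request only when a key is configured.
key = os.environ.get("ANTHROPIC_API_KEY")
if key:
    with urllib.request.urlopen(build_request("Hello, Claude", key)) as response:
        message = json.load(response)
    # Print only the text blocks from the response content.
    print("".join(b["text"] for b in message["content"] if b["type"] == "text"))
```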

## How it compares to the current lineup

| Model | Context | Max output | Price / MTok | Thinking | Default effort | Knowledge cutoff |
| :---- | :---- | :---- | :---- | :---- | :---- | :---- |
| [Claude Fable 5.2](https://platform.claude.com/docs/en/models/fable-5-2/overview) | 1M | 128K | $8 / $40 | Adaptive (always on) | `high` | Jun 2026 |
| [Claude Opus 5.6](https://platform.claude.com/docs/en/models/opus-5-6/overview) | 1M | 128K | $4 / $20 | Adaptive (always on) | `medium` | Oct 2026 |
| **Claude Opus 4.8** (this model) | 1M | 128K | $5 / $25 | Adaptive | `high` | Jan 2026 |
| [Claude Sonnet 5.6](https://platform.claude.com/docs/en/models/sonnet-5-6/overview) | 1M | 128K | $2 / $10 | Adaptive (always on) | `medium` | Oct 2026 |
| [Claude Haiku 5.5](https://platform.claude.com/docs/en/models/haiku-5-5/overview) | 1M | 128K | From $0.10 / $0.50 | Adaptive | `medium` | Jun 2026 |

* **Context:** On the current tokenizer (introduced with Claude Opus 4.7), 1M tokens is roughly 555k words or 2.5M Unicode characters. Models released before Claude Opus 4.7 fit about 750k words in 1M tokens, or roughly 150k words in 200K tokens.
* **Max output:** The limit on the synchronous Messages API. On the Message Batches API, Claude Opus 5.5, Claude Opus 5, Claude Sonnet 5.5, Claude Sonnet 5, Claude Haiku 5.5, Claude Opus 4.8, Claude Opus 4.7, Claude Opus 4.6, and Claude Sonnet 4.6 support up to 300K output tokens with the `output-300k-2026-03-24` beta header.
* **Price / MTok:** Base input / output price per million tokens. Batch API requests are 50% off. Prompt cache reads cost 10% of the base input price, with two exceptions: 2.5% on Claude Fable 5.2, Claude Mythos 5.2, Claude Fable 5.1, and Claude Mythos 5.1; and 5% on Claude Opus 5.6, Claude Opus 5.5, Claude Sonnet 5.6, and Claude Sonnet 5.5. See [Pricing](https://platform.claude.com/docs/en/about-claude/pricing) for the full list.
* **Thinking:** Adaptive thinking lets the model decide how much to think, steered by the `effort` parameter. Extended thinking is the manual mode on earlier models, where you set `budget_tokens` yourself.
* **Default effort:** The `effort` parameter’s default on the Claude API. Models without a value don’t support the parameter.
* **Knowledge cutoff:** The reliable knowledge cutoff, meaning the date through which the model’s knowledge is most extensive and reliable.
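
The tokenizer ratios and cache read percentages in these notes are enough for a rough comparison across the lineup. This sketch estimates the token count of a document from its word count and derives each model's cache read rate. The words-per-token ratios are approximations, the 300,000-word document and all function names are hypothetical, and Claude Haiku 5.5 is left out because its price is listed only as a starting point.

```python
from decimal import Decimal
from math import ceil

# Approximate words per 1M tokens; real counts vary with the text.
WORDS_PER_MTOK = {"current": 555_000, "before-opus-4.7": 750_000}

# Model -> (base input price in $ / MTok, cache read fraction of that price).
LINEUP = {
    "Claude Fable 5.2": (Decimal("8"), Decimal("0.025")),
    "Claude Opus 5.6": (Decimal("4"), Decimal("0.05")),
    "Claude Opus 4.8": (Decimal("5"), Decimal("0.10")),
    "Claude Sonnet 5.6": (Decimal("2"), Decimal("0.05")),
}


def estimate_tokens(words: int, tokenizer: str = "current") -> int:
    """Hypothetical helper: rough token count for a word count, rounded up."""
    return ceil(words * 1_000_000 / WORDS_PER_MTOK[tokenizer])


def cache_read_rate(model: str) -> Decimal:
    """Hypothetical helper: cache read price in $ / MTok."""
    base_input, fraction = LINEUP[model]
    return base_input * fraction


words = 300_000  # Hypothetical document size.
print(estimate_tokens(words))                     # 540541
print(estimate_tokens(words, "before-opus-4.7"))  # 400000
for name in LINEUP:
    print(f"{name}: ${cache_read_rate(name):.2f} / MTok cache read")
```

Under these figures, the same text takes about 35% more tokens on the current tokenizer, and a cache read costs $0.50 / MTok on Claude Opus 4.8 compared with $0.20 / MTok on Claude Opus 5.6.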

## Specifications

### Model IDs

| Platform | Model ID |
| :---- | :---- |
| Claude API | `claude-opus-4-8` |
| [Amazon Bedrock](https://platform.claude.com/docs/en/build-with-claude/claude-in-amazon-bedrock) | `anthropic.claude-opus-4-8` |
| [Amazon Bedrock (bedrock-runtime)](https://platform.claude.com/docs/en/build-with-claude/claude-on-amazon-bedrock-legacy) | `global.anthropic.claude-opus-4-8` |
| [Claude Models on Google Cloud (Google managed)](https://platform.claude.com/docs/en/build-with-claude/claude-models-on-google-cloud/google-managed) | `claude-opus-4-8` |
| [Microsoft Foundry](https://platform.claude.com/docs/en/build-with-claude/claude-in-microsoft-foundry) | `claude-opus-4-8` |
| [Claude Platform on AWS](https://platform.claude.com/docs/en/build-with-claude/claude-platform-on-aws) | `claude-opus-4-8` |
| [Claude Models on Google Cloud (Anthropic managed)](https://platform.claude.com/docs/en/build-with-claude/claude-models-on-google-cloud/anthropic-managed) | `claude-opus-4-8` |
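
Only the two Amazon Bedrock integrations add a prefix to the model ID. If one codebase targets several platforms, a small lookup keeps the IDs in one place. In this sketch the IDs come from the table, while the platform keys and the `model_id` function are hypothetical names chosen for illustration.

```python
BASE_ID = "claude-opus-4-8"

# Hypothetical platform keys -> prefix each platform adds to the base ID.
PLATFORM_PREFIXES = {
    "claude-api": "",
    "bedrock": "anthropic.",
    "bedrock-runtime": "global.anthropic.",
    "google-cloud-google-managed": "",
    "microsoft-foundry": "",
    "claude-platform-on-aws": "",
    "google-cloud-anthropic-managed": "",
}


def model_id(platform: str) -> str:
    """Hypothetical helper: return the Claude Opus 4.8 ID for a platform key."""
    try:
        return PLATFORM_PREFIXES[platform] + BASE_ID
    except KeyError:
        # Fail loudly instead of falling back to an ID the platform may reject.
        raise ValueError(f"unknown platform: {platform}") from None


print(model_id("bedrock-runtime"))  # global.anthropic.claude-opus-4-8
```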

### Pricing

| Feature | Value |
| :---- | :---- |
| Input | $5 / MTok |
| Output | $25 / MTok |
| [5m cache write](https://platform.claude.com/docs/en/build-with-claude/prompt-caching) | $6.25 / MTok |
| [1h cache write](https://platform.claude.com/docs/en/build-with-claude/prompt-caching) | $10 / MTok |
| [Cache read](https://platform.claude.com/docs/en/build-with-claude/prompt-caching) | $0.50 / MTok |
| [Batch API](https://platform.claude.com/docs/en/build-with-claude/batch-processing) | 50% discount on input and output |

[Full price list](https://platform.claude.com/docs/en/about-claude/pricing)
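
Each token category is billed at its own rate, so the cost of a request is the sum of tokens times rate for each category. This sketch applies the rates in the pricing table. It halves the rates for Batch API requests, which are 50% off; check the full price list for how batching combines with caching. The function name, category keys, and token counts are hypothetical.

```python
from decimal import Decimal

# Claude Opus 4.8 rates in $ / MTok. The keys are hypothetical labels.
RATES = {
    "input": Decimal("5"),
    "output": Decimal("25"),
    "cache_write_5m": Decimal("6.25"),
    "cache_write_1h": Decimal("10"),
    "cache_read": Decimal("0.50"),
}


def estimate_cost(usage: dict[str, int], batch: bool = False) -> Decimal:
    """Hypothetical helper: total cost in dollars for a token breakdown."""
    total = Decimal("0")
    for category, tokens in usage.items():
        rate = RATES[category]
        if batch:
            rate /= 2
        total += rate * tokens / 1_000_000
    return total


# $1.00 input + $1.25 output + $0.625 cache write + $0.50 cache read
mixed = {"input": 200_000, "output": 50_000, "cache_write_5m": 100_000, "cache_read": 1_000_000}
print(f"${estimate_cost(mixed):.3f}")  # $3.375

# ($1.00 input + $1.25 output) at half price
print(f"${estimate_cost({'input': 200_000, 'output': 50_000}, batch=True):.3f}")  # $1.125
```

`Decimal` avoids the rounding drift that binary floats introduce when many small charges are summed.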

### Capabilities

| Feature | Value |
| :---- | :---- |
| [Context window](https://platform.claude.com/docs/en/build-with-claude/context-windows) | 1M tokens |
| Max output | 128K tokens |
| [Max output (Batch API, beta)](https://platform.claude.com/docs/en/build-with-claude/batch-processing#extended-output-beta) | 300K tokens |
| [Thinking](https://platform.claude.com/docs/en/build-with-claude/thinking) | Adaptive |
| [Default effort](https://platform.claude.com/docs/en/build-with-claude/effort) | `high` |
| Input → output | Text and images → text |
| Reliable knowledge cutoff | Jan 2026 |
| Training data cutoff | Jan 2026 |
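
Output above 128K tokens requires both the Batch API and the `output-300k-2026-03-24` beta header. This sketch builds a one-request batch payload with adaptive thinking and an explicit effort level, and adds the beta header only when it is needed. The `anthropic-beta` header name, the `requests` / `custom_id` / `params` layout, and the `thinking` and `output_config` fields are assumptions not stated on this page, so verify them against the batch, thinking, and effort docs. `build_batch` and the `long-report` ID are hypothetical, and K is read as 1,000.

```python
import json

SYNC_LIMIT = 128_000        # Assumption: "128K" read as 128,000.
BATCH_BETA_LIMIT = 300_000  # Assumption: "300K" read as 300,000.
EXTENDED_OUTPUT_BETA = "output-300k-2026-03-24"


def build_batch(custom_id: str, prompt: str, max_tokens: int, effort: str = "high"):
    """Hypothetical helper: return (extra_headers, body) for a one-request batch."""
    if not 1 <= max_tokens <= BATCH_BETA_LIMIT:
        raise ValueError(f"max_tokens must be between 1 and {BATCH_BETA_LIMIT}")
    headers = {}
    if max_tokens > SYNC_LIMIT:
        # Assumption: betas are enabled through the anthropic-beta header.
        headers["anthropic-beta"] = EXTENDED_OUTPUT_BETA
    # Assumption: the field names below; confirm them in the API reference.
    body = {
        "requests": [
            {
                "custom_id": custom_id,
                "params": {
                    "model": "claude-opus-4-8",
                    "max_tokens": max_tokens,
                    "thinking": {"type": "adaptive"},
                    "output_config": {"effort": effort},
                    "messages": [{"role": "user", "content": prompt}],
                },
            }
        ]
    }
    return headers, body


headers, body = build_batch("long-report", "Write the full report.", 200_000)
print(headers)  # {'anthropic-beta': 'output-300k-2026-03-24'}
print(json.dumps(body, indent=2))
```

Setting `effort` explicitly, even to this model's default of `high`, keeps the setting fixed if you later switch to a model with a different default, such as Claude Opus 5.6 (`medium`).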

### Availability

| Feature | Value |
| :---- | :---- |
| [Status](https://platform.claude.com/docs/en/about-claude/model-deprecations) | Active (legacy) |
| Released | May 28, 2026 |
| Retirement | Not sooner than May 28, 2027 |
| Platforms | Claude API, [Amazon Bedrock](https://platform.claude.com/docs/en/build-with-claude/claude-in-amazon-bedrock), [Amazon Bedrock (bedrock-runtime)](https://platform.claude.com/docs/en/build-with-claude/claude-on-amazon-bedrock-legacy), [Claude Models on Google Cloud (Google managed)](https://platform.claude.com/docs/en/build-with-claude/claude-models-on-google-cloud/google-managed), [Microsoft Foundry](https://platform.claude.com/docs/en/build-with-claude/claude-in-microsoft-foundry), [Claude Platform on AWS](https://platform.claude.com/docs/en/build-with-claude/claude-platform-on-aws), [Claude Models on Google Cloud (Anthropic managed)](https://platform.claude.com/docs/en/build-with-claude/claude-models-on-google-cloud/anthropic-managed) |
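
May 28, 2027 is the earliest possible retirement date, not a scheduled one. One way to use it is as a planning deadline in a build or monitoring check. In this sketch the 90-day window and both function names are hypothetical, and the model deprecations page remains the source for the actual date.

```python
from datetime import date

# Earliest possible retirement; the actual date may be later.
EARLIEST_RETIREMENT = date(2027, 5, 28)


def days_guaranteed(today: date) -> int:
    """Hypothetical helper: days left before retirement becomes possible."""
    return max((EARLIEST_RETIREMENT - today).days, 0)


def should_plan_migration(today: date, window_days: int = 90) -> bool:
    """Hypothetical helper: True inside an assumed 90-day planning window."""
    return days_guaranteed(today) <= window_days


print(days_guaranteed(date(2026, 5, 28)))  # 365
if should_plan_migration(date.today()):
    print("Plan the migration from claude-opus-4-8.")
```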

## Resources

<CardGroup cols={3}>
  <Card title="Migrate to Claude Opus 5.6" icon="arrows-left-right" href="https://platform.claude.com/docs/en/models/opus-5-6/migration-guide#migrating-from-claude-opus-4-8">
    What changes when moving from Claude Opus 4.8 to Claude Opus 5.6.
  </Card>

  <Card title="Claude Opus 5.6" icon="arrow-right" href="https://platform.claude.com/docs/en/models/opus-5-6/overview">
    The current Opus model: overview, specs, and resources.
  </Card>

  <Card title="Prompting Claude Opus 4.8" icon="lightbulb" href="https://platform.claude.com/docs/en/build-with-claude/prompt-engineering/prompting-claude-opus-4-8">
    Behavioral differences and prompting patterns specific to Claude Opus 4.8.
  </Card>
</CardGroup>

## Reference

<CardGroup cols={3}>
  <Card title="System prompt" icon="text" href="https://platform.claude.com/docs/en/release-notes/system-prompts/overview#claude-opus-4-8">
    The system prompt Claude Opus 4.8 uses on claude.ai and the Claude apps.
  </Card>

  <Card title="System card" icon="file" href="https://www.anthropic.com/claude-opus-4-8-system-card">
    Safety evaluations and deployment decisions for Claude Opus 4.8.
  </Card>

  <Card title="Pricing" icon="coins" href="https://platform.claude.com/docs/en/about-claude/pricing">
    Full price list, including batch discounts and prompt caching rates.
  </Card>

  <Card title="Model IDs and versioning" icon="fingerprint" href="https://platform.claude.com/docs/en/about-claude/models/model-ids-and-versions">
    How model IDs, aliases, and pinned snapshots work.
  </Card>

  <Card title="Model deprecations" icon="clock" href="https://platform.claude.com/docs/en/about-claude/model-deprecations">
    Lifecycle status and retirement commitments for every Claude model.
  </Card>
</CardGroup>